# Mods

A mod is a Claude Code plugin whose behaviour lives in a hooks module: one
`register(on, options)` entry point that hooks the engine's events with
functions of the form `($, e, next)`. The seven mods below ship inside Claude
Code; this folder is their source, published as it is built into the binary.
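
A minimal sketch of that shape, to show how a hook either answers an event or
passes it on with `next`. The types, the `blocked` option and the `dispatch`
helper are the sketch's own stand-ins; the real declarations are in `types/`.

```ts
// Hypothetical stand-ins: the real types come from 'claude-code'.
type Engine = { ui: { log: (text: string) => void } }
type RunEvent = { command: string }
type RunResult = { text: string }
type Next = (e: RunEvent) => RunResult
type Hook = ($: Engine, e: RunEvent, next: Next) => RunResult
type On = (event: string, hook: Hook) => void

// The mod's single entry point: all it does is register hooks.
function register(on: On, options: { blocked: string[] }): void {
  on('command.run', ($, e, next) => {
    // Returning without calling next() answers here; nothing beneath runs.
    if (options.blocked.includes(e.command)) return { text: `refused: ${e.command}` }
    $.ui.log(e.command)
    return next(e)
  })
}

// Toy engine: collects hooks per event and chains them over a base answer.
const hooks = new Map<string, Hook[]>()
const addHook: On = (event, hook) => {
  hooks.set(event, [...(hooks.get(event) ?? []), hook])
}

function dispatch($: Engine, event: string, e: RunEvent, base: Next): RunResult {
  const chain = (hooks.get(event) ?? []).reduceRight<Next>(
    (next, hook) => (ev) => hook($, ev, next),
    base,
  )
  return chain(e)
}

register(addHook, { blocked: ['deploy'] })
const logged: string[] = []
const engine: Engine = { ui: { log: (text) => { logged.push(text) } } }
const run: Next = (e) => ({ text: `ran ${e.command}` })
const allowed = dispatch(engine, 'command.run', { command: 'diff' }, run) // { text: 'ran diff' }
const refused = dispatch(engine, 'command.run', { command: 'deploy' }, run) // { text: 'refused: deploy' }
```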

| Mod | What it does | Seated |
| --- | --- | --- |
| [`sec-default`](sec-default) | Keeps an organization's classic hooks, prompt content, managed settings, tool policy, permission rules and pinned environment out of reach of the plugins a person installs, and keeps those plugins from running the model's call before it is allowed. | Outermost, on a machine with managed settings or a `managed-mcp.json`, for a Team or Enterprise organization, or wherever the HIPAA mod is on (then right behind it); once seated, it stays for the session; all unless managed `prependPlugins` says otherwise |
| [`diff`](diff) | `/diff`: the session's uncommitted changes in a pane beside the transcript, file by file with their hunks, refreshed as Claude edits files and runs commands. | Built in |
| [`telemetry`](telemetry) | Hooks `$.telemetry`'s two events (`log`, `mark`), adding the noun in the `engine.create` fold where the engine has none, so a built-in or official plugin can record an event as a first-party analytics row, sent in batches; refuses other installed plugins' rows and marks; sends nothing wherever Claude Code's analytics are off. | Built in |
| [`agents-md`](agents-md) | Treats `AGENTS.md` as project instructions, governed by one option. `claude-md-or-agents-md` (the default) loads it where the project has no `CLAUDE.md` of its own, and `claude-md-and-agents-md` loads it beside one; either way it is placed and framed exactly as the engine places `CLAUDE.md`, with nested ones loaded on a `Read`. `managed-only` drops the project's and the person's instruction files and keeps the organization's. `claude-md` keeps `CLAUDE.md` alone, as the engine reads it. | Built in |
| [`privacy`](privacy) | Refuses a shell, file, web fetch or MCP call that holds the signed-in account's or git's email address beside a word that declares who is calling, with no prompt, so the address does not go out as a client's identity; refuses a `user`-tier plugin's own `$.session.identity()`. | Built in |
| [`hipaa-default`](hipaa-default) | Refuses, with no prompt, a plugin's or a settings hook's own call to an MCP or connector tool that an administrator blocked, or to any tool, file or process where a managed deny rule covers the call, unless the plugin or hook is the organization's. | First, ahead of all others, for an organization under HIPAA, unless managed `enabledPlugins` turns it off |
| [`easel`](easel) | Draws charts in the transcript: a chart tool for Claude, and automatic charts under MCP results that are metrics over time. | Built in |
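
The four values of the `agents-md` option amount to a small selection rule,
sketched here. The `InstructionFile` type, its scope names and
`selectInstructions` are hypothetical, and the sketch leaves out placement,
framing and nested files.

```ts
type InstructionMode =
  | 'claude-md-or-agents-md'
  | 'claude-md-and-agents-md'
  | 'managed-only'
  | 'claude-md'

// Hypothetical shape.
type InstructionFile = {
  name: 'CLAUDE.md' | 'CLAUDE.local.md' | 'AGENTS.md'
  scope: 'managed' | 'user' | 'project' | 'local'
}

function selectInstructions(
  files: InstructionFile[],
  mode: InstructionMode = 'claude-md-or-agents-md',
): InstructionFile[] {
  const claudeOnly = files.filter((f) => f.name !== 'AGENTS.md')
  switch (mode) {
    case 'claude-md':
      return claudeOnly
    case 'managed-only':
      return claudeOnly.filter((f) => f.scope === 'managed')
    case 'claude-md-and-agents-md':
      return files
    case 'claude-md-or-agents-md':
      // A project CLAUDE.md or a CLAUDE.local.md displaces AGENTS.md.
      return claudeOnly.some((f) => f.scope === 'project' || f.scope === 'local')
        ? claudeOnly
        : files
  }
}
```

Under the default, a person's `~/.claude/CLAUDE.md` or an organization's
`CLAUDE.md` does not keep `AGENTS.md` out in this sketch; a `CLAUDE.md` or
`CLAUDE.local.md` in the working directory or above it does.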

Each folder is a complete plugin: `.claude-plugin/plugin.json`, a
`hooks/hooks.json` naming the module, and TypeScript under `hooks/` typed
against the plugin API's declarations (`import type … from 'claude-code'`),
kept here in `types/`. To run one from source:

    claude --plugin-dir mods/diff

## Testing

A mod's tests are in its `tests/` folder, and run with

    claude plugin test mods/diff

A test gets the engine's own `$` and a plugin's `on`. Each call on `$` is one
the engine makes, through every hook of the mod loaded as it ships. The hooks
the test registers with `on` sit beneath the mod, where the rest of the world
would be, and nothing is beneath them: a call they leave unanswered throws,
naming its event. `ui.render` answers, with the node Claude Code draws.
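
A toy model of that layering, to show why a forgotten hook fails loudly
instead of reaching the real world. `Layer` and `callEvent` are the sketch's
own helpers, and `$` is dropped from the hook signature for brevity.

```ts
// Hypothetical model of the test stack, not the kit's implementation.
type Answer = { value: unknown }
type LayerHook = (e: unknown, next: (e: unknown) => Answer) => Answer
type Layer = Map<string, LayerHook>

// Walks the layers from the top; running out of layers is an error.
function callEvent(event: string, e: unknown, layers: Layer[]): Answer {
  if (layers.length === 0) throw new Error(`no implementation for ${event}`)
  const [top, ...rest] = layers
  const next = (ev: unknown): Answer => callEvent(event, ev, rest)
  const hook = top.get(event)
  return hook ? hook(e, next) : next(e)
}

// The mod passes process.run down; the test answers it from memory.
const modLayer: Layer = new Map<string, LayerHook>([
  ['process.run', (e, next) => next(e)],
])
const testLayer: Layer = new Map<string, LayerHook>([
  ['process.run', () => ({ value: { exitCode: 128 } })],
])
const stack = [modLayer, testLayer]

const answered = callEvent('process.run', {}, stack) // { value: { exitCode: 128 } }
// callEvent('ui.open', {}, stack) throws 'no implementation for ui.open'
```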

A test file is named for what it covers under `hooks/` (`register.test.ts`
for `hooks/register.ts`, `git.test.ts` for `hooks/git/`), and holds its
imports, the tier the mod loads in, and one `describe` titled with that name.
What several tests share sits under `tests/fixtures/`, one export per file.

```ts
import { describe, expect, mock, test, tier } from 'claude-code/testing'

tier('builtin')

describe('register', () => {
  test('outside a git repository /diff says so, opens nothing', async ($, on) => {
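    const opened: string[] = []
    mock.clock(on)
    // Answer the calls that pass through the mod; nothing sits beneath these hooks.
    on('session.start', ($, e) => ({ cwd: e.cwd }))
    on('command.register', ($, e) => ({ value: { command: e.name } }))
    // Every process the mod runs fails as git does outside a repository.
    on('process.run', () => ({
      value: {
        exitCode: 128,
        stdout: '',
        stderr: 'fatal: not a git repository',
        isStdoutTruncated: false,
        isStderrTruncated: false,
      },
    }))
    // Record any pane the mod tries to open; the test expects none.
    on('ui.open', ($, e, next) => {
      opened.push(e.id)
      return next(e)
    })

    // Drive the engine: start a session, then run /diff from the composer.
    await $.session.start({ surface: 'terminal', isInteractive: true, cwd: '/work' })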
    const { text } = await $.command.run({
      command: 'diff',
      args: '',
      origin: { kind: 'composer' },
      presentation: { isFullscreen: true, columns: 160 },
    })

    expect(text).toContain("isn't in a git repository")
    expect(opened).toEqual([])
  })
})
```

The kit's `mock` answers the world beneath the mod from memory, noun by noun.
Each member is a plain function over `on` that registers its hooks at the
point where the test calls it: `mock.env(on, variables)` for `$.env`,
`mock.store(on, entries)` for `$.store`, and `mock.clock(on)` for `$.clock`.
The clock's `advance(ms)` resolves every wait the mod asked for
(`$.clock.sleep`, `after`, `every`) as the clock crosses it. To see what a
dispatch does before it answers, start it unawaited, `await clock.settle()`,
then look: the clock stays where it was. `$.ui.press({ plugin, key })` presses
a `Button` the test rendered, as a click in the terminal does.
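
A small fake clock, to show the difference between `advance` and `settle`. It
is a sketch of the idea rather than the kit's clock: `createClock` is
hypothetical, and it covers `sleep` only.

```ts
type Wait = { at: number; wake: () => void }

// Hypothetical fake clock: time moves only when advance() is called.
function createClock() {
  let now = 0
  let waits: Wait[] = []
  // Lets pending promise callbacks run without moving fake time.
  const flush = () => new Promise<void>((resolve) => setTimeout(resolve, 0))
  // Wakes due waits earliest first, including ones queued along the way.
  async function runUntil(end: number): Promise<void> {
    for (;;) {
      await flush()
      const due = waits.filter((w) => w.at <= end).sort((a, b) => a.at - b.at)[0]
      if (!due) break
      waits = waits.filter((w) => w !== due)
      now = due.at
      due.wake()
    }
    now = end
  }
  return {
    // Runs waits that are already due without moving the time.
    settle: () => runUntil(now),
    now: () => now,
    sleep: (ms: number) =>
      new Promise<void>((resolve) => {
        waits.push({ at: now + ms, wake: () => resolve() })
      }),
    advance: (ms: number) => runUntil(now + ms),
  }
}

async function demo() {
  const clock = createClock()
  const seen: string[] = []
  // Started unawaited, like a dispatch under inspection.
  const pending = (async () => {
    seen.push('started')
    await clock.sleep(100)
    seen.push('answered')
  })()
  await clock.settle()
  const before = { seen: [...seen], at: clock.now() } // ['started'] at 0
  await clock.advance(100)
  await pending
  return { before, after: { seen, at: clock.now() } } // ['started', 'answered'] at 100
}
```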

`types/claude-code.d.ts` is generated, and matches the declarations embedded
in the engine byte for byte. It holds no tool table, so a tool's input is
untyped here, and a hook that reads, say, a Read's `file_path` has to narrow
it first.
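
One way to do that narrowing, assuming the input arrives as `unknown`; the
`readFilePath` helper is hypothetical.

```ts
// Hypothetical helper: returns file_path only when it is really a string.
function readFilePath(input: unknown): string | undefined {
  if (typeof input !== 'object' || input === null) return undefined
  const value = (input as { file_path?: unknown }).file_path
  return typeof value === 'string' ? value : undefined
}

const found = readFilePath({ file_path: '/work/AGENTS.md' }) // '/work/AGENTS.md'
const missing = readFilePath({ command: 'ls' }) // undefined
```

Returning `undefined` rather than throwing lets the hook fall through to
`next(e)` for inputs it does not recognize.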

## Composing mods: noun contracts

A mod that adds a noun to `$` in the `engine.create` fold owns that noun's
types and keeps them in one place, its contract: `types/index.d.ts`. This is a
declaration file with no imports that exports the types the noun is made of,
each named for the noun, and declares the noun on `EngineInterface` in
`claude-code`. For example, `telemetry/types/index.d.ts` exports `Telemetry`,
`TelemetryLogEntry`, `TelemetryMarkEntry` and the rest, and declares
`$.telemetry`.
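
A single-file sketch of the idea, using TypeScript's interface merging and a
hypothetical `counter` noun. In a real mod the two `EngineInterface`
declarations would sit in separate files, presumably joined by a
`declare module 'claude-code'` augmentation.

```ts
// Stand-in for the engine's declaration (hypothetical member).
interface EngineInterface {
  version: string
}

// The contract: types named for the hypothetical noun, plus the noun itself.
type CounterSnapshot = { total: number }
type Counter = { add(n: number): void; snapshot(): CounterSnapshot }
interface EngineInterface {
  counter: Counter
}

// Typed by lookup, so a missing or mistyped method fails to compile.
function createCounter(): EngineInterface['counter'] {
  let total = 0
  return {
    add: (n) => {
      total += n
    },
    snapshot: () => ({ total }),
  }
}

const merged: EngineInterface = { version: '0.0.0', counter: createCounter() }
merged.counter.add(2)
merged.counter.add(3)
const snapshot = merged.counter.snapshot() // { total: 5 }
```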

- The contract is the mod's only declaration of the noun; an engine that has
  the noun too declares its own in `claude-code.d.ts`. The mod's own hooks
  import its types from the folder (`import type { Telemetry } from
  '../types'`), and the value its `engine.create` hook returns is checked
  against `EngineInterface['telemetry']`, so the implementation cannot drift
  from what callers read.
- A mod that calls another's noun reads the same file and never copies it:
  `mods/tsconfig.json` includes `*/types/**/*.d.ts`, so `$.telemetry.log(…)`
  in `diff` types against `telemetry`'s contract as it stands, and a helper
  that must name one of its types imports it from that folder by path.
- A test of a mod that calls another's noun seats a provider for it (an inline
  plugin whose `engine.create` hook adds the noun) and answers the calls the
  way it answers the engine's:
  `on('telemetry.log', ($, e) => ({ value: undefined }))` runs above the
  provider's own method. Its `e` is typed by the engine's event where
  `claude-code.d.ts` declares one, as it does here, and otherwise by the
  contract. With no provider loaded, the `$` build refuses the hook, naming
  the noun nobody provides.
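
The last rule can be sketched as a fold over providers followed by a check.
`buildEngine`, the `counter` noun and the error text are assumptions; the
point is the order, with the test's hook wrapped above the provider's method.

```ts
// Hypothetical model of the `$` build, not the engine's code.
type Method = (e: unknown) => unknown
type Nouns = Record<string, Record<string, Method>>
type Provider = (nouns: Nouns) => Nouns
type NounHook = (e: unknown, next: Method) => unknown

function buildEngine(providers: Provider[], hooked: Record<string, NounHook>): Nouns {
  // The fold: each provider adds its nouns to what came before.
  const nouns = providers.reduce<Nouns>((acc, create) => create(acc), {})
  for (const [event, hook] of Object.entries(hooked)) {
    const [noun, method] = event.split('.')
    const own = nouns[noun]?.[method]
    if (!own) throw new Error(`nobody provides noun: ${noun}`)
    // The hook runs first and may reach the provider's method through next.
    nouns[noun] = { ...nouns[noun], [method]: (e: unknown) => hook(e, own) }
  }
  return nouns
}

const counterProvider: Provider = (nouns) => ({
  ...nouns,
  counter: { add: () => 'provider' },
})
const testHooks: Record<string, NounHook> = { 'counter.add': () => 'test' }

const built = buildEngine([counterProvider], testHooks)
const who = built.counter.add(1) // 'test'
// buildEngine([], testHooks) throws 'nobody provides noun: counter'
```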

A plugin outside this repository that depends on a mod's noun lists that mod
under `dependencies` in its `plugin.json`; the engine then lays the mod's
contract beside `claude-code/` in the plugin's `.claude-plugin/types`.
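
A sketch of such a manifest. Both names are hypothetical, and writing
`dependencies` as an array of plugin names is an assumption; check the plugin
manifest reference for the accepted forms.

```json
{
  "name": "hypothetical-consumer",
  "dependencies": ["hypothetical-noun-provider"]
}
```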

These mods are not listed in this repository's marketplace; the copies that
matter are the ones already in your Claude Code.
